---
name: xlsx
description: "Use this skill any time a spreadsheet file is the primary input or output. This means any task where the user wants to: open, read, edit, or fix an existing .xlsx, .xlsm, .xltx, .csv, or .tsv file (e.g., adding columns, computing formulas, formatting, charting, cleaning messy data); create a new spreadsheet from scratch or from other data sources; or convert between tabular file formats. Trigger especially when the user references a spreadsheet file by name or path — even casually (like \"the xlsx in my downloads\") — and wants something done to it or produced from it. Also trigger for cleaning or restructuring messy tabular data files (malformed rows, misplaced headers, junk data) into proper spreadsheets. The deliverable must be a spreadsheet file. Do NOT trigger when the primary deliverable is a Word document, HTML report, standalone Python script, database pipeline, or Google Sheets API integration, even if tabular data is involved."
license: Complete terms in LICENSE.txt
---

# XLSX creation, editing, and analysis

| Task | Approach |
|---|---|
| **Create** or **edit** with formulas/formatting | `openpyxl` — see gotchas below |
| **Bulk data** in or out | `pandas` (`read_excel`, `to_excel`) |
| **Quick look** at a sheet | `markitdown file.xlsx` — `## SheetName` per sheet; reads `.xlsm` too. No cell coordinates, so don't plan edits from it |
| **Read** a model (formulas *and* values) | two `load_workbook` passes — see gotchas |

> `openpyxl`, `pandas`, and `markitdown` are preinstalled — do not run `pip install` first; write the script and import directly. Only if an import fails (or the `markitdown` command is missing): `pip install` the missing package.

> Script paths below are relative to this skill's directory.

## Requirements for every output

- **Professional font** (Arial, Times New Roman) throughout, unless the user says otherwise.
- **Zero formula errors.** Never ship while `recalc.py` reports `errors_found`; the one exception is under `not_computed` below. If you think an error predates you, prove it: load the *original* with `data_only=True` and look at that cell. An error you introduced looks exactly like one you inherited.
- **Use formulas, never hardcoded results.** Write `sheet['B10'] = '=SUM(B2:B9)'`, not the Python-computed total. The sheet must recalculate when its inputs change.
- **Follow the user's spec literally.** Exact tab names, exact column headers, and the formula they spelled out. A redesign that computes something else fails, however elegant.
- **Document every assumption and hardcoded number** where the reader will see it — a cell comment, or an adjacent cell at a table's end. Cite a real source when one exists (`Source: Company 10-K, FY2024, Page 45, Revenue Note, [SEC EDGAR URL]`); when the number came from the user, say so plainly.
- **A workbook *you create* for someone to fill in** needs a short legend naming which cells to edit, and one example row of realistic values showing the expected format. Never add such a row to a file you were asked to edit.
- **Editing an existing file: match its conventions exactly.** They override every guideline here. Find its designated input cells first — a distinct font color, fill, or shading marks them — write only there, and leave every existing formula untouched.
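
A minimal sketch of the font, formula, and documentation rules on a new sheet. The tab name, headers, figures, and comment author are hypothetical; the user's spec would replace them.

```python
from openpyxl import Workbook
from openpyxl.comments import Comment
from openpyxl.styles import Font

# Hypothetical inputs: eight monthly figures that land in B2:B9.
monthly = [120, 135, 128, 142, 150, 147, 160, 158]

wb = Workbook()
sheet = wb.active
sheet.title = "Revenue"  # hypothetical tab name
sheet.append(["Month", "Revenue"])
for month, value in enumerate(monthly, start=1):
    sheet.append([month, value])

# A live formula, not sum(monthly), so the total follows its inputs.
sheet["A10"] = "Total"
sheet["B10"] = "=SUM(B2:B9)"

# Record where the hardcoded numbers came from, next to the numbers.
sheet["B2"].comment = Comment("Source: B2:B9 were supplied by the user.", "model")

# One font throughout; bold only the header and total rows.
for row in sheet.iter_rows():
    for cell in row:
        cell.font = Font(name="Arial", bold=cell.row in (1, 10))
```

Follow with `wb.save("output.xlsx")` and a recalculation.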

## Recalculate (mandatory whenever the file contains formulas)

openpyxl writes formulas as strings with **no cached values**. Until you recalculate, every
formula cell reads back as `None` to anything reading cached values — `pandas`,
`load_workbook(data_only=True)`, and most previewers.
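
A small sketch of that behavior, using an in-memory file and hypothetical cell contents:

```python
from io import BytesIO

from openpyxl import Workbook, load_workbook

# Hypothetical sheet: two constants and one formula.
wb = Workbook()
ws = wb.active
ws["A1"], ws["A2"], ws["A3"] = 2, 3, "=A1+A2"
buffer = BytesIO()
wb.save(buffer)
data = buffer.getvalue()

# The default load returns formula strings; data_only=True returns cached values.
formulas = load_workbook(BytesIO(data)).active
values = load_workbook(BytesIO(data), data_only=True).active

print(formulas["A3"].value)  # =A1+A2
print(values["A1"].value)    # 2 (constants are stored as values)
print(values["A3"].value)    # None (nothing has computed it yet)
```

Recalculating fills in those cached values: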

```bash
python scripts/recalc.py output.xlsx [timeout_seconds]   # default 30
```

LibreOffice computes the formulas **on a copy**, only their values go into your file, and you get JSON:
`status` (`success` | `errors_found`), `total_formulas`, `total_errors`, and an
`error_summary` naming up to 100 cells per error type (`locations_truncated` says how many it
withheld — trust `total_errors`, not the length of the list). Fix what it names and run it
again. **JSON with an `error` key instead of a `status` means nothing was recalculated**, and
only that case exits non-zero — `errors_found` exits 0, so never treat a clean exit as a clean
workbook.
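
One way to act on the report instead of the exit code, assuming `recalc.py` prints its JSON to stdout. The helper names and the sample report are hypothetical.

```python
import json
import subprocess
import sys


def parse_report(stdout):
    """Hypothetical helper: raise if nothing was recalculated, else return the report."""
    report = json.loads(stdout)
    if "status" not in report:
        raise RuntimeError(f"nothing was recalculated: {report.get('error')}")
    return report


def is_clean(report):
    """Hypothetical helper: judge by status and total_errors, never by exit code."""
    return report["status"] == "success" and report["total_errors"] == 0


def recalc(path, timeout_seconds=30):
    """Run the script from the skill directory. Assumption: the JSON arrives on stdout."""
    proc = subprocess.run(
        [sys.executable, "scripts/recalc.py", path, str(timeout_seconds)],
        capture_output=True,
        text=True,
    )
    return parse_report(proc.stdout)


# Hypothetical report: the script would exit 0 here, yet the workbook is not clean.
sample = parse_report('{"status": "errors_found", "total_formulas": 12, "total_errors": 2}')
print(is_clean(sample))  # False
```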

**A green recalc proves your formulas *evaluate*, not that they are *right*.** An off-by-one
range or a reference to the wrong row yields a clean, error-free file with wrong numbers.
Write 2–3 formulas first and check they pull the values you expect, before building out a grid.
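
A sketch of such a spot check: compare recalculated cells with numbers computed independently in Python. `spot_check` and the figures are hypothetical, and the sheet below stands in for one loaded with `data_only=True` after a recalc.

```python
import math

from openpyxl import Workbook


def spot_check(ws, expected):
    """Hypothetical helper: return {cell: (got, want)} for every cell that disagrees."""
    mismatches = {}
    for ref, want in expected.items():
        got = ws[ref].value
        is_number = isinstance(got, (int, float))
        if not is_number or not math.isclose(got, want, rel_tol=1e-9, abs_tol=1e-9):
            mismatches[ref] = (got, want)
    return mismatches


# Hypothetical inputs in B2:B9.
inputs = [10, 20, 30, 40, 50, 60, 70, 80]
ws = Workbook().active
for row, value in enumerate(inputs, start=2):
    ws.cell(row=row, column=2, value=value)

# Stand-in for the cached result of an off-by-one =SUM(B2:B8): valid, but wrong.
ws["B10"] = sum(inputs[:-1])

result = spot_check(ws, {"B10": sum(inputs)})
print(result)  # {'B10': (280, 360)}
```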

**`not_computed` lists formulas LibreOffice cannot evaluate, even on `success`**: those that use a
function it lacks (`_xlfn.XLOOKUP`, `_xlfn.LET`…) or link to another workbook
(`='[1]Returns Analysis'!$B$2`). These cells keep whatever cached value they held; after an openpyxl
save they hold none until Excel opens the file. If you need their numbers sooner, read the original
with `data_only=True`, and keep the formulas in place. A sound formula that depends on a listed one,
directly or indirectly, also reports `#NAME?`: leave it and tell the user. A cell that tests a listed
one (`IFERROR(B1,0)`) gets the fallback LibreOffice computed, and a kept value may be stale: say so.
After editing sheet XML, delete each changed formula's `<v>` element: a mistaken formula that keeps
its cached value is only listed under `not_computed`, not reported as an error.
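
A minimal sketch of removing those `<v>` elements with a text edit, which leaves the rest of the XML byte for byte as it was. It assumes unprefixed `<c>`, `<f>`, and `<v>` tags and double-quoted attributes; the helper name and sample row are hypothetical.

```python
import re


def drop_cached_values(sheet_xml, refs):
    """Hypothetical helper: remove <v> from the named cells, if they hold a formula."""

    def strip(match):
        opening, body, closing = match.groups()
        if "<f" in body:  # leave constants alone
            body = re.sub(r"<v>.*?</v>|<v\s*/>", "", body, flags=re.S)
        return opening + body + closing

    for ref in refs:
        # Assumption: unprefixed tags. (?<!/) skips self-closing <c .../> cells.
        pattern = rf'(<c\b[^>]*?\sr="{re.escape(ref)}"[^>]*(?<!/)>)(.*?)(</c>)'
        sheet_xml = re.sub(pattern, strip, sheet_xml, flags=re.S)
    return sheet_xml


# Hypothetical row: B1 was edited to A1*3 but still caches its old result, 4.
row = '<row r="1"><c r="A1"><v>2</v></c><c r="B1"><f>A1*3</f><v>4</v></c></row>'
cleaned = drop_cached_values(row, ["B1"])
print(cleaned)  # <row r="1"><c r="A1"><v>2</v></c><c r="B1"><f>A1*3</f></c></row>
```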

## Choosing formulas that survive verification

LibreOffice implements fewer functions than Excel, and a formula it cannot evaluate has no value
until Excel opens the file.

- **Prefer Excel-2007-era functions** — `SUMIFS`, `INDEX`, `MATCH`, `IFERROR`, `SUMPRODUCT` — which need no prefix.
- **Six post-2007 functions work, but only with an `_xlfn.` prefix**, because openpyxl writes your formula into the XML verbatim and Excel stores post-2007 names prefixed (its UI hides the prefix): `_xlfn.TEXTJOIN`, `_xlfn.CONCAT`, `_xlfn.IFS`, `_xlfn.SWITCH`, `_xlfn.MAXIFS`, `_xlfn.MINIFS`. Written bare, each yields `#NAME?`.
- **Never use `XLOOKUP`, `XMATCH`, `SORT`, `FILTER`, `UNIQUE`, or `SEQUENCE`.** The runtime's LibreOffice cannot evaluate them, and a version that can fills only the top-left cell of their result, since an openpyxl-written file has no spill metadata. Use `INDEX`/`MATCH` for lookups, and sort, filter, and de-duplicate in Python before writing the cells.
- A missing `)` is reported as `unbalanced brackets`. A call with too few arguments (`=ROUND(A1)`) is not reported: LibreOffice returns a value, and Excel may offer to repair the file.
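
The prefix and never-use rules can be sketched as a filter run on each formula before it is written. `prepare_formula` and the `Prices` sheet are hypothetical, and the filter is a regex heuristic, not a formula parser.

```python
import re

NEEDS_PREFIX = re.compile(r"(?<![\w.])(TEXTJOIN|CONCAT|IFS|SWITCH|MAXIFS|MINIFS)\(", re.I)
NEVER_USE = re.compile(r"(?<!\w)(XLOOKUP|XMATCH|SORT|FILTER|UNIQUE|SEQUENCE)\(", re.I)
# String literals and quoted sheet names, which must pass through unchanged.
QUOTED = re.compile(r"""("(?:[^"]|"")*"|'(?:[^']|'')*')""")


def prepare_formula(formula):
    """Hypothetical helper: add _xlfn. where needed, reject functions on the never-use list."""
    parts = QUOTED.split(formula)
    for i in range(0, len(parts), 2):  # even indices lie outside quotes
        banned = NEVER_USE.search(parts[i])
        if banned:
            raise ValueError(f"{banned.group(1).upper()} cannot be verified")
        parts[i] = NEEDS_PREFIX.sub(lambda m: f"_xlfn.{m.group(1).upper()}(", parts[i])
    return "".join(parts)


prefixed = prepare_formula("=MAXIFS(B:B,C:C,1)-SUMIFS(B:B,C:C,1)")
print(prefixed)  # =_xlfn.MAXIFS(B:B,C:C,1)-SUMIFS(B:B,C:C,1)

# Exact-match lookup without XLOOKUP, against a hypothetical Prices sheet.
lookup = prepare_formula("=INDEX(Prices!$B$2:$B$99,MATCH(A2,Prices!$A$2:$A$99,0))")
```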

## openpyxl gotchas

- **Reading a model takes two loads.** `data_only=True` yields cached values with the formulas gone; the default yields formula strings with no values. One pass cannot give you both.
- **`data_only=True` is destructive if you save.** That workbook has no formulas left, so saving replaces every one with a literal — permanently.
- **`data_only=True` on a file openpyxl just wrote returns `None` for every formula cell**: run `recalc.py` first. (A formula whose result is `""` also reads back as `None`.)
- **Merged cells: write the top-left anchor only.** Every other cell in the range is a `MergedCell` whose `.value` is read-only.
- **`.xlsm` loses its macros unless you pass `keep_vba=True`** to `load_workbook`.
- **A sheet name containing a space must be quoted** in a cross-sheet reference: `='Assumptions Inputs'!$B$5`. Unquoted, it evaluates to `#VALUE!`.
- **Saving an uploaded workbook with openpyxl drops its text boxes, shapes, and slicers.** Before saving, search the file's `xl/drawings/` parts for `<xdr:sp ` (with the space) and look for an `xl/slicers/` part; if you find either, tell the user or edit the sheet XML directly.
- **Nothing mends a malformed workbook**: an unclosed quote in a number format (`'0.00 "USD'`), a defined name starting with `=`, or duplicate or empty table headers are saved as written, and Excel may offer to repair the file.
- **Partly bold or italic cell text is flattened** unless `load_workbook(rich_text=True)`; such a `.value` is then a `CellRichText`, not a `str`.
- **Every new formula needs its own `number_format`** (date, %, currency): nothing infers it, so a date shows as `45337` and 30% as `0.3`.
- **Override the defaults on every new chart.** Set `chart.roundedCorners = False`; set `.overlay = False` on its legend and on each title you gave it (`chart.legend`, `chart.title`, `chart.x_axis.title`…); and, if it has axes (not pie or doughnut), set `chart.x_axis.delete = False` and `chart.y_axis.delete = False`. Otherwise Excel may round the frame, draw the title or legend over the plot, or draw no axes.
- **With a `DateAxis`, set `chart.y_axis.crossAx = 500`**, or Excel may offer to repair the file.
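
The shape-and-slicer check and the chart settings can be sketched as two helpers. Their names, the sample data, and the chart titles are hypothetical.

```python
import zipfile
from io import BytesIO

from openpyxl import Workbook
from openpyxl.chart import BarChart, Reference
from openpyxl.chart.axis import DateAxis


def lossy_parts(path):
    """Hypothetical helper: list package parts holding shapes, text boxes, or slicers."""
    found = []
    with zipfile.ZipFile(path) as package:  # an .xlsx file is a ZIP archive
        for name in package.namelist():
            is_drawing = name.startswith("xl/drawings/") and name.endswith(".xml")
            if name.startswith("xl/slicers/"):
                found.append(name)
            elif is_drawing and b"<xdr:sp " in package.read(name):
                found.append(name)
    return found


def tidy_chart(chart):
    """Hypothetical helper: call it after the titles are assigned."""
    chart.roundedCorners = False
    # Pie and doughnut charts have no axis attributes, hence getattr.
    x_axis, y_axis = getattr(chart, "x_axis", None), getattr(chart, "y_axis", None)
    axes = [axis for axis in (x_axis, y_axis) if axis is not None]
    for axis in axes:
        axis.delete = False
    for item in [chart.legend, chart.title] + [axis.title for axis in axes]:
        if item is not None:
            item.overlay = False
    if isinstance(x_axis, DateAxis):
        y_axis.crossAx = 500


# Hypothetical data and titles.
wb = Workbook()
ws = wb.active
for row in [("Region", "Sales"), ("North", 10), ("South", 14)]:
    ws.append(row)

chart = BarChart()
chart.title = "Sales by region"
chart.y_axis.title = "Sales"
chart.add_data(Reference(ws, min_col=2, min_row=1, max_row=3), titles_from_data=True)
chart.set_categories(Reference(ws, min_col=1, min_row=2, max_row=3))
tidy_chart(chart)
ws.add_chart(chart, "D2")

saved = BytesIO()
wb.save(saved)
at_risk = lossy_parts(saved)  # a non-empty list means: tell the user first
```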

## Financial models

These conventions apply unless the user says otherwise or the existing file already does something else.

**Color:** blue text (`0,0,255`) for hardcoded inputs and scenario levers · black for formulas ·
green (`0,128,0`) for links to another sheet · red (`255,0,0`) for links to another file ·
yellow fill (`255,255,0`) for key assumptions and cells the user should fill in.
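
A sketch of picking the color from a cell's content, meant for input and formula cells rather than labels. `style_cell` and the sample cells are hypothetical, and the link detection is a heuristic that assumes external links use the `[1]` index form.

```python
import re

from openpyxl import Workbook
from openpyxl.styles import Font, PatternFill

# The RGB values above as ARGB hex strings.
BLUE, BLACK, GREEN, RED = "FF0000FF", "FF000000", "FF008000", "FFFF0000"
YELLOW_FILL = PatternFill(fill_type="solid", fgColor="FFFFFF00")


def style_cell(cell, key_assumption=False):
    """Hypothetical helper: set the font color by what the cell holds."""
    value = cell.value
    if not (isinstance(value, str) and value.startswith("=")):
        color = BLUE   # hardcoded input
    elif re.search(r"(?<!\w)\[\d+\]", value):
        color = RED    # assumption: [n] marks a link to another file
    elif "!" in value:
        color = GREEN  # assumption: "!" marks a reference to another sheet
    else:
        color = BLACK  # formula on the same sheet
    cell.font = Font(name="Arial", color=color)
    if key_assumption:
        cell.fill = YELLOW_FILL


ws = Workbook().active
ws["B1"] = 0.05
ws["B2"] = "=B1*2"
ws["B3"] = "='Assumptions Inputs'!$B$5"
ws["B4"] = "='[1]Returns Analysis'!$B$2"
style_cell(ws["B1"], key_assumption=True)
for ref in ("B2", "B3", "B4"):
    style_cell(ws[ref])
```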

**Numbers:** currency `$#,##0`, with the unit named in the header (`Revenue ($mm)`) · negatives
in parentheses and zeros as `-`, including in percentages (`$#,##0;($#,##0);-` and
`0.0%;(0.0%);-`) · percentages `0.0%`, **stored as fractions** (`0.15` renders `15.0%`; storing
`15` renders `1500.0%`) · valuation multiples `0.0x` · years as text (`"2024"`, never `2,024`).
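
These formats can be applied as in the sketch below. The labels and figures are hypothetical.

```python
from openpyxl import Workbook

# Format sections are positive;negative;zero.
CURRENCY = "$#,##0;($#,##0);-"
PERCENT = "0.0%;(0.0%);-"
MULTIPLE = "0.0x"

# Hypothetical rows: label, value, number format.
rows = [
    ("Fiscal year", "2024", "@"),       # a str, with the text format
    ("Revenue ($mm)", 1250, CURRENCY),  # unit named in the label
    ("Growth", 0.15, PERCENT),          # a fraction, not 15
    ("EV / EBITDA", 8.5, MULTIPLE),
]

ws = Workbook().active
for index, (label, value, number_format) in enumerate(rows, start=1):
    ws.cell(row=index, column=1, value=label)
    ws.cell(row=index, column=2, value=value).number_format = number_format
```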

**Structure:** every assumption in its own labeled cell, referenced by the formulas that use it
(`=B5*(1+$B$6)`, never `=B5*1.05`) · formulas consistent across every projection period, since a
lone edited cell mid-row is the commonest silent error · guard denominators that can be zero.
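
A minimal projection sketch, assuming a hypothetical layout with the base revenue in `B5` and the growth rate in `B6`. Generating the row in a loop keeps every period on the same formula.

```python
from openpyxl import Workbook
from openpyxl.utils import get_column_letter

# Hypothetical layout and figures.
ws = Workbook().active
ws["A4"], ws["B4"] = "Year", "2024"
ws["A5"], ws["B5"] = "Revenue ($mm)", 100
ws["A6"], ws["B6"] = "Growth rate", 0.05  # the assumption has its own labeled cell
ws["B6"].number_format = "0.0%"
ws["A7"] = "Change on prior year"

for offset, col in enumerate(range(3, 6), start=1):  # columns C to E
    prev, cur = get_column_letter(col - 1), get_column_letter(col)
    ws[f"{cur}4"] = str(2024 + offset)
    # Relative reference to the prior period, absolute reference to the assumption.
    ws[f"{cur}5"] = f"={prev}5*(1+$B$6)"
    ws[f"{cur}5"].number_format = "$#,##0;($#,##0);-"
    # Guard the denominator: a zero prior period yields 0 instead of #DIV/0!.
    ws[f"{cur}7"] = f"=IF({prev}5=0,0,{cur}5/{prev}5-1)"
    ws[f"{cur}7"].number_format = "0.0%;(0.0%);-"

print(ws["C5"].value)  # =B5*(1+$B$6)
```

Testing the denominator directly, rather than wrapping the cell in `IFERROR`, lets unrelated errors such as `#REF!` still surface in the recalc report.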

## Dependencies

`openpyxl`, `pandas`, `markitdown` (pip, preinstalled — install only if an import fails or the command is missing) · LibreOffice (`soffice`, auto-configured for sandboxed environments via `scripts/office/soffice.py`)
